# Blocks

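A block written as text (`doc-machine`, `doc-calls`, `doc-schema`, `doc-code`, `doc-flow`, `doc-tree`, `doc-draft`) keeps its **source text in `<script type="text/plain">…</script>` as its first child**. Inside it `<`, `>` and generics are safe; only a literal `</script>` ends it early. Without the wrapper the first stray `<` cuts the block short, and pack reports an error.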
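
A minimal sketch of why the wrapper matters. The `Queue` type and the `id` are made up for illustration.

```html
<!-- Hypothetical type. Any source with angle brackets needs the same wrapper. -->
<doc-schema id="queue" lang="ts" title="Queue">
<script type="text/plain">
type Queue<T> = { items: Array<T>; max: number }
</script>
</doc-schema>
```

Outside the `script`, the HTML parser would read `<T>` as a start tag.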

One convention runs through the line-based blocks: start a line with **`+`** for added or proposed, **`-`** for removed, **`~`** for changed.

Everything the reader can see is a comment target: claims, code lines, call rows, arrows, `data-ref` elements in mockups, quotes, notes, list items. You write nothing for that.

## `doc-plan` and `doc-claim`

| Attribute | On | Does |
|---|---|---|
| `open="0…3"` or `open="needs"` | `doc-plan` | how far the tree starts open. Default `0`: every claim closed, so the page starts as the list of level-1 claims. Leave it at the default. `needs` opens only the paths to decisions |
| `aux="shared"` / `aux="scope"` | `doc-claim` | marks one of the two unnumbered branches that come last |
| `at="path:line"` | level-3 `doc-claim` | a tap on the call row with the same `@ path:line` opens this claim. With no `<p>`, the file name becomes the claim |
| `id` | `doc-claim` | for links: `<a href="#id">`. A link into a closed claim opens the way to it |

The first child of a claim is a `<p>` with the claim; `<code>` and `<b>` are fine inside it. Then one exhibit, such as a mock, a call tree or a slice of code. Then, if needed, a `doc-ask` or a `doc-note`. Then child claims.

The reader gets: numbered claims; a tap on a claim opens it and every claim under it; a count of decisions on every closed parent; parents that stay pinned while scrolling; a comment button on every claim.
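
A sketch of one branch three levels deep, plus the two last branches. The claim text, the `id` and the `schedule` function are made up; a real plan may need more for pack's tree check.

```html
<!-- Claim text, id and schedule() are hypothetical. -->
<doc-plan>
  <doc-claim id="send-later">
    <p>The composer gets a <b>Send later</b> button.</p>
    <doc-mock frame="none" w="440"><template><span class="btn">Send later ▾</span></template></doc-mock>
    <doc-claim>
      <p>The button posts to a new endpoint.</p>
      <doc-calls>
<script type="text/plain">
~ <Composer/>             @ web/src/composer/Composer.tsx:41
+   POST /api/scheduled   @ web/src/api/scheduled.ts:9
</script>
      </doc-calls>
      <!-- Level 3: same path:line as the call row. No <p>, so the file name is the claim. -->
      <doc-claim at="web/src/api/scheduled.ts:9">
        <doc-code title="scheduled.ts · sketch" lang="ts">
<script type="text/plain">
export const schedule = (body: unknown) =>
  fetch('/api/scheduled', { method: 'POST', body: JSON.stringify(body) })
</script>
        </doc-code>
      </doc-claim>
    </doc-claim>
  </doc-claim>
  <doc-claim aux="shared"><p>…</p></doc-claim>
  <doc-claim aux="scope"><p>…</p></doc-claim>
</doc-plan>
```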

## `doc-changes` — the size of the proposed change

```html
<doc-changes new="5" changed="4" deleted="1"></doc-changes>
```

Put it in the `<header>`, after the `h1`. It shows “Proposed · 10 files · +5 new · ~4 changed · −1 deleted”, like a diff stat. Count files only. Leave out an attribute that is zero. Do not write the number of decisions here; the page counts them.
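
A sketch of the placement for a plan that deletes nothing. The title and the counts are made up.

```html
<!-- Hypothetical title and counts. No file is deleted, so `deleted` is left out. -->
<header>
  <h1>Send Later in the Composer</h1>
  <doc-changes new="2" changed="1"></doc-changes>
</header>
```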

## `doc-mock` — real HTML in a frame, scaled to fit

```html
<doc-mock frame="none" w="440"><template>
<div class="ui">
  <div class="ft"><span class="btn pri">Send</span><span class="btn" data-ref="later">Send later ▾</span></div>
</div></template>
  <doc-pin ref="later" title="New button">Send is unchanged.</doc-pin>
</doc-mock>

<doc-mock frame="terminal" title="postbox" w="470"><template><span class="dim">></span> postbox send --at "mon 8:00"
<span class="g">✓</span> Scheduled for <b>Mon 8:00</b></template></doc-mock>
```

- `frame="none|browser|phone|desktop|terminal"`. `w` is the width you design at. The mock renders at that width in a shadow root and scales down to the column. `h` clips the height. `url` and `title` fill the chrome. `label` sits above, `caption` below.
- **Draw the smallest region that makes the point**: one card, one menu, one row, at `w` ≤ 480 with `frame="none"`. It then stays readable on a phone. A full window works as an overview only; add `thumbnail` to mark it as deliberate.
- Write real markup with inline styles or a `<style>` in the template. Several mocks of one app share CSS through one page-level `<style data-mock-shared>…</style>`.
- The terminal frame is a dark mono surface with helpers: `<b>`, `.dim .g .r .y .b .m .o .inv .box`. Keep it to `w` ≤ 480, about 55 columns.
- `data-ref="name"` makes an element a comment target. `<doc-pin ref="name" title="…">` puts a numbered pin on its corner (`anchor="tr|tl|br|bl|r|l|c"`, `offset="dx,dy"`). `at="x%,y%"` places a pin with no element. A pin only describes: the reader taps the number and reads it, but comments on the mockup, not on the pin. The `title` is the point, in a few words; the body is optional and one sentence long. Pin only what the reader must notice. Give pins on neighbouring elements different anchors so they do not overlap.
- **A behaviour whose output is text** (a CLI, a log, a generated file) is a `frame="terminal"` mock, or a `doc-code` of the output.
- `<doc-shot src="before.png">` does the same for a screenshot. Use screenshots for UI that exists and mocks for UI that does not.
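
A before-and-after sketch that uses shared CSS and both kinds of pin. The styles and pin text are made up.

```html
<!-- Hypothetical styles, shared by every mock on the page. -->
<style data-mock-shared>
  .btn { padding: 6px 12px; border: 1px solid #999; border-radius: 6px }
</style>

<!-- A screenshot has no elements, so the pin uses at. -->
<doc-shot src="before.png">
  <doc-pin at="80%,90%" title="Only one action"></doc-pin>
</doc-shot>

<!-- Neighbouring buttons, so the two pins sit on opposite corners. -->
<doc-mock frame="none" w="360" label="After"><template>
<span class="btn" data-ref="send">Send</span> <span class="btn" data-ref="later">Send later ▾</span>
</template>
  <doc-pin ref="send" anchor="tl" title="Unchanged"></doc-pin>
  <doc-pin ref="later" anchor="tr" title="New button">Opens the time menu.</doc-pin>
</doc-mock>
```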

## `doc-machine` — a lifecycle, with the screen for each state

```html
<doc-machine name="msg" caption="Dashed green is proposed.">
<script type="text/plain">
machine msg initial scheduled
state scheduled   # Saved. Waiting for its time.
state sending     # The worker holds it.
state sent      final   # Moved to Sent.
state failed      # Kept, with the error.
state cancelled final   # Back in Drafts.

| scheduled | sending | sent |
| cancelled | failed  | .    |

scheduled -due->    sending   : at send_at
sending   -ok->     sent      : 250
sending   -fail->   failed    : error
scheduled -cancel-> cancelled : Cancel
failed    -cancel-> cancelled : Cancel
+ failed  -retry->  sending   : retry ×3
</script>
  <div data-state="scheduled"><doc-mock …>…</doc-mock></div>     <!-- the screen while in that state -->
  <div data-state="failed"><doc-mock …>…</doc-mock></div>
</doc-machine>
```

- `machine name initial id` comes first. A state is `state id [final]  # one short sentence`. An arrow is `from -event-> to : label`. It shows its label, or the event name if it has none, so keep labels to a key, a code or two words.
- **The `| a | b | . |` rows place the states**, like ASCII art. Put the main path on the top row and the ways out below it. Without a grid the layout is automatic and labels overlap once arrows cross.
- The reader sees the diagram, one line about the current state, and that state's screen. A tap on a state moves there. Arrows out of it light up.
- `+` and `-` work on arrows only. Use `+` for an arrow that hangs on a decision. If the whole machine is new, mark nothing.
- Pack refuses states that cannot be reached and dead ends that are not `final`. Keep it to 8 states at most.
- The current state is published like a `doc-ask` answer, under the machine's name: `<div data-if="msg=failed">…</div>` shows only in that state.
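
A sketch of a machine that is new as a whole, so no arrow is marked. The name `draft`, its states and the note are made up.

```html
<!-- Hypothetical machine. Every state is reachable; the one dead end is final. -->
<doc-machine name="draft">
<script type="text/plain">
machine draft initial editing
state editing         # The user is typing.
state saving          # The request is in flight.
state saved   final   # Stored on the server.

| editing | saving | saved |

editing -save-> saving
saving  -ok->   saved   : 200
saving  -fail-> editing : error
</script>
</doc-machine>
<!-- Shown only while the reader is on the saving state. -->
<div data-if="draft=saving"><doc-note tone="info">Send is disabled here.</doc-note></div>
```

The first arrow has no label, so it shows `save`.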

## `doc-calls` — what changes, as call trees

```html
<doc-calls title="Scheduling" caption="Tap the second call to open its code.">
<script type="text/plain">
~ <Composer/>                                  @ web/src/composer/Composer.tsx:41
+   <**SendLaterMenu**/>                       @ web/src/composer/SendLaterMenu.tsx:12
+     POST /api/scheduled                      @ web/src/api/scheduled.ts:9
-   legacyQueue(message)                       @ web/src/composer/queue.ts:30   -- no longer used
?   trackScheduled()                           @ web/src/metrics.ts:14          -- proposed; strike it if not wanted
    saveDraft()                                @ web/src/drafts.ts:22
</script>
</doc-calls>
```

- One call per line. Column 0 is the mark: `+` new call, `-` removed, `~` changed entrypoint, `?` proposed (drawn dashed), a space for context. An entrypoint's text starts at column 2, marked or not. Each level adds 2 spaces.
- `**bold**` marks a **new symbol**. A `+` row without bold is a new call to something that exists.
- End a line with `@ path:line` and, if needed, `-- one clause`. A blank line starts a new entrypoint.
- A tap on a row opens the code there. Pack embeds ±6 lines when it can find the file (`--root <repo>`, `ref="<sha>"`), so always write `@ path:line`. Files that do not exist yet open nothing. For a new function in a file that exists, cite the line it goes after. Either way, give an important new call a level-3 claim with a sketch; a tap then opens that claim as well.
- The reader can **strike** or comment on any marked row: the two buttons show on hover, or after a tap. A struck row takes its subtree with it, and the response lists it. `files` adds a pane of files touched. `<template for="symbol">…</template>` hangs any block off a row.
- Keep one tree under about 15 rows in a plan.
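
A sketch with two entrypoints, the files pane and a block hung off a row. All function names and every path except `server/src/mail/send.ts` are made up.

```html
<!-- Hypothetical calls. The blank line starts a second, unmarked entrypoint. -->
<doc-calls title="Sending" files>
<script type="text/plain">
~ startServer()       @ server/src/main.ts:20
+   **runWorker**()   @ server/src/scheduled/worker.ts:1
+     send(message)   @ server/src/mail/send.ts:20   -- exists; new caller

  listScheduled()     @ server/src/api/list.ts:8
?   trackListed()     @ server/src/metrics.ts:5      -- proposed
</script>
  <template for="runWorker"><doc-note tone="risk">Two workers could claim one message.</doc-note></template>
</doc-calls>
```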

## `doc-schema` — a data shape, as text in its own language

```html
<doc-schema id="table" lang="sql" diff title="scheduled_messages" caption="Green is proposed. Red goes away.">
<script type="text/plain">
 CREATE TABLE scheduled_messages (
   id       uuid PRIMARY KEY,
-  state    text NOT NULL,
+  status   text NOT NULL CHECK (status IN ('scheduled','sent','failed')),
   send_at  timestamptz NOT NULL
 );
</script>
</doc-schema>
```

- `lang` is required: `ts`, `sql`, `proto`, `json`, `py`, `graphql`, whatever the project states the shape in. In untyped code, write a JSDoc typedef or an object literal with a comment per key (`lang="js"`). `title` names it. Give it an `id` so edits survive a reload.
- If the shape already exists in the code, cite it: `src="path" lines="a-b"` fills the block from the file.
- `diff` marks a change: `+`, `-`, and a leading space on every other line.
- Notes are comments in that language, a clause long. Show the 5 to 10 members that matter, then `// … 14 more`.
- The reader can comment on a line and press **Edit**. An edit comes back as a diff.
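
A sketch of the two other cases: a shape cited from a file, and a shape in untyped code. The path, line range and members are made up.

```html
<!-- Hypothetical path and lines. Pack fills the block, so it has no script. -->
<doc-schema id="user" lang="ts" title="User" src="server/src/types.ts" lines="4-12"></doc-schema>

<!-- Hypothetical shape in untyped code: an object literal, one comment per key. -->
<doc-schema id="job" lang="js" title="job">
<script type="text/plain">
const job = {
  id: '',               // message id
  userId: '',           // who scheduled it
  sendAt: 0,            // epoch milliseconds
  status: 'scheduled',  // scheduled, sent or failed
  tries: 0,             // sends attempted so far
  // … 3 more
}
</script>
</doc-schema>
```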

## `doc-code` — a slice of code, with pins

```html
<doc-code src="server/src/mail/send.ts" lines="20-34" hl="27">
  <doc-pin line="27" tone="warn" title="Throws on a refused address">The worker must catch this.</doc-pin>
</doc-code>

<doc-code title="limits.ts · sketch" lang="ts">
<script type="text/plain">
export async function assertUnderLimit(userId: string) {
  if (await store.countScheduled(userId) >= 50) throw new LimitError(50)
}
</script>
</doc-code>
```

- **Code that exists:** `src` + `lines="a-b"` (`lines="40"` is one line). Pack reads the file under `--root`, and stamps the commit if that is a git checkout. `ref="<sha|branch>"` reads it from git.
- **Code that does not exist:** paste a sketch and say “sketch” in `title`. `lang` sets the highlighting. `start="38"` sets the first line number.
- **A change to code that exists:** add `diff` and `file="path"`, and paste unified-diff lines. `start="N"` or an `@@ -a,b +c,d @@` header numbers the gutter. One file per block. Never cut lines out of the middle of a hunk. A diff is a proposal already, so it needs no “sketch”.
- `doc-pin line="N"` uses the number shown in the gutter (`old="N"` for a removed line). `tone="info|warn|risk|ok"`. A pin says what the line is, in a clause.
- Show 10 to 25 lines. `hl="4-5,9"` highlights lines. `wrap` soft-wraps long lines. `caption` adds a line under the header. `collapsed` starts it closed.
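
A sketch of the `diff` case, kept short to show the numbering. The path, the hunk and `MAX` are made up.

```html
<!-- Hypothetical file and hunk: 3 old lines from line 2, 4 new lines from line 2. -->
<doc-code diff file="server/src/scheduled/limits.ts" lang="ts">
<script type="text/plain">
@@ -2,3 +2,4 @@
   const count = await store.countScheduled(userId)
-  if (count > 50) throw new LimitError(50)
+  if (count >= MAX) throw new LimitError(MAX)
+  return MAX - count
 }
</script>
  <doc-pin old="3" tone="warn" title="Off by one">Lets a 51st message through.</doc-pin>
  <doc-pin line="3" tone="ok" title="Stops at the limit"></doc-pin>
</doc-code>
```

Both pins say 3: `old` points at the removed line, `line` at the added one.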

## `doc-ask` — a decision

```html
<doc-ask id="retry">
  <p>Should a failed send retry on its own?</p>
  <label><input type="radio" name="retry" value="3" checked> Yes, 3 times, 5 minutes apart</label>
  <label><input type="radio" name="retry" value="no"> No <small>the user presses “Try again”</small></label>
</doc-ask>
<div data-if="retry=no"><doc-note tone="warn">Then claim 4 fires on the first failure.</doc-note></div>
```

- It is a form. Radios pick one; checkboxes that share a `name` pick several; `<textarea name>` and `<input type=text name>` take text; `<input type=range name min max value>` is a scale; `<ol class="rank" data-name="x"><li data-value="a">` is a drag-to-rank list. `<div class="opts-row">` lays short options side by side.
- The first `<p>` is the question, 15 words at most.
- **`checked` is your recommendation.** It gets a “suggested” tag, and “I changed nothing” is then a full answer. Never leave a radio group without one.
- A `name` belongs to one control, or one radio or checkbox group, and must be unique on the page.
- `data-if="name=value"` on any element shows it only under that answer. It also takes `!=`, `~` for contains, and `&&` to combine conditions. Use it for consequences.
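
A sketch with checkboxes, free text and a ranked list. The questions and names are made up.

```html
<!-- Hypothetical questions and names. checked marks the recommendation. -->
<doc-ask id="notify">
  <p>How should the user hear about a failed send?</p>
  <div class="opts-row">
    <label><input type="checkbox" name="notify" value="banner" checked> Banner</label>
    <label><input type="checkbox" name="notify" value="email"> Email</label>
  </div>
  <textarea name="notify-why"></textarea>
</doc-ask>

<doc-ask id="order">
  <p>Which part should ship first?</p>
  <ol class="rank" data-name="order">
    <li data-value="menu">The menu</li>
    <li data-value="worker">The worker</li>
  </ol>
</doc-ask>
```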

## `doc-quote` — who asked, in their words

```html
<details class="thread"><summary>Why · 2 requests</summary>
  <doc-quote via="prompt" from="the user">add send later to the composer… it must never go out early</doc-quote>
  <doc-quote via="github" from="dana" at="2026-03-02" href="https://…">…</doc-quote>
</details>
```

`via="prompt|slack|github|doc|email|meeting|transcript"`. Quote, do not paraphrase. Trim with `…`.

## `doc-note`

`<doc-note tone="info|warn|risk|ok|idea"><strong>Risk</strong> One or two sentences.</doc-note>`. Use it under an exhibit for a risk the reader should weigh.
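
A sketch of where the note sits inside a claim. The claim and the note text are made up.

```html
<!-- Hypothetical text. Order: claim, exhibit, note. -->
<doc-claim>
  <p>A worker sends each message at its time.</p>
  <doc-code src="server/src/mail/send.ts" lines="20-34"></doc-code>
  <doc-note tone="risk"><strong>Risk</strong> If the worker is down, messages go out late.</doc-note>
</doc-claim>
```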

## Also in the runtime

Reach for these only when nothing above fits.

```html
<doc-flow caption="Two stores feed one function.">       <!-- parts and how they connect; ≤ 12 nodes, 2–3 columns -->
<script type="text/plain">
api  = API / routes.ts
db   = scheduled_messages [db]
+ wk = Worker / worker.ts [green]
| api | db |
| .   | wk |
api -> db : insert
wk -> db : claim
</script>
</doc-flow>

<doc-tree caption="One new folder.">                       <!-- which files exist -->
<script type="text/plain">
server/src/
  + scheduled/     # all new
  ~ mail/send.ts   # called, not changed
</script>
</doc-tree>

<doc-draft id="copy" label="The failure notice">            <!-- long text the reader should edit; comes back as a diff -->
<script type="text/plain">
We tried 3 times. It is in Scheduled.
</script>
</doc-draft>
```

For a few steps in order, use plain cards: `<div class="cols"><div class="card"><h4>1 · Reader</h4><p>…</p></div>…</div>`.
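
A sketch with three steps written out. The headings and text are made up.

```html
<!-- Hypothetical steps. The number goes in each heading by hand. -->
<div class="cols">
  <div class="card"><h4>1 · User</h4><p>Picks a time.</p></div>
  <div class="card"><h4>2 · API</h4><p>Stores the message.</p></div>
  <div class="card"><h4>3 · Worker</h4><p>Sends it when due.</p></div>
</div>
```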

## pack.mjs

```
node runtime/pack.mjs plan.html [--root <repo>]… [-o out.html] [--lint-only] [--artifact] [--quiet]
```

- Lints every block with the same parsers the browser uses, and checks the shape of the claim tree.
- Fills `src=` blocks and call-row excerpts from `--root` (or from git with `ref=`). With several `--root`s it looks in each in order, then beside the page. It reads nothing outside those folders, refuses files that look like they hold a secret, and ends by listing every file whose code is now inside the page. Check that list before you publish or share.
- Inlines the runtime and local images. Writes `plan.packed.html`, or the file named by `-o`.
- `--artifact` also writes `plan.artifact.html`, the page without its own `<html>` and `<body>`, for a host that adds them.
- Errors stop the write. Warnings flag blocks over the budgets for word count and phone width: fix them or accept them knowingly.
